# Systems that know accounts, not households

These rules cover a system whose records are accounts and the people or entities that own them. A custodian is one such system. It has no household object to look up.

**Find the household's accounts yourself, before the system's read goes out.** Search the system's client and account-owner records by the household members' names. Show the advisor every account the search returned, even one whose owner's name doesn't match. For each one, give the owner's name, the masked account number, and the city and state the system gives. Then ask which accounts belong to this household. A read can't do this for you, because which accounts make up a household is the advisor's to say. A joint account, a trust account or an account under a maiden name can all belong to the household without a name match. Asking which accounts belong is the household question the skill already asks. When another question is open, ask this one in the same message.
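
A minimal sketch of that message, assuming the search has already run. `SearchHit`, its fields, `candidate_message` and the question's wording are hypothetical names for illustration, not the system's API. The sample records are made up.

```python
from dataclasses import dataclass


@dataclass(frozen=True)
class SearchHit:
    """Hypothetical shape of one account the search returned."""
    owner_name: str
    masked_number: str  # assumed to be masked already
    city: str
    state: str


def candidate_message(hits: list[SearchHit], open_questions: list[str]) -> str:
    """List every hit, then ask the household question beside any open ones."""
    # No filter on owner_name: a trust or maiden-name account must still appear.
    lines = [
        f"- {h.owner_name}, {h.masked_number}, {h.city}, {h.state}" for h in hits
    ]
    # Assumed wording; the question shares one message with the open ones.
    questions = [*open_questions, "Which of these accounts belong to this household?"]
    return "\n".join([*lines, "", *questions])


# Made-up records: the second owner name matches no household member.
hits = [
    SearchHit("Ana Example", "****1111", "Austin", "TX"),
    SearchHit("Oak Street Trust", "****2222", "Austin", "TX"),
]
print(candidate_message(hits, ["Which period should the review cover?"]))
```

The function never sees the household's names, so it has no way to drop an account for failing to match them.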

**A name on an account is not always an owner.** Owner records can list people who have authority over an account but don't own it. An agent under a power of attorney is one example. A view-only contact is another. A search by name finds these people too. Where the system gives each person's role, check whether an account's only match is such a person. If it is, list that account apart from the others. Put the role beside the name: "[name] is [role] on this account, not an owner". Never present that account as the household's own.
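
One way to make that split, as a sketch. `Match`, `split_by_role` and the role strings in `OWNER_ROLES` are assumptions; each system names its roles its own way. The sample accounts are made up.

```python
from dataclasses import dataclass
from typing import Optional

# Assumption: the role strings a system might use for owners.
OWNER_ROLES = {"owner", "joint owner"}


@dataclass(frozen=True)
class Match:
    """Hypothetical record of one person the name search matched."""
    name: str
    role: Optional[str]  # None when the system gives no role


def split_by_role(
    accounts: list[tuple[str, list[Match]]],
) -> tuple[list[str], list[tuple[str, list[str]]]]:
    """Return (main list, accounts listed apart with their role labels)."""
    main, apart = [], []
    for masked_number, matches in accounts:
        # Set apart only when every match has a known role that isn't an owner's.
        non_owners_only = bool(matches) and all(
            m.role is not None and m.role not in OWNER_ROLES for m in matches
        )
        if non_owners_only:
            labels = [
                f"{m.name} is {m.role} on this account, not an owner" for m in matches
            ]
            apart.append((masked_number, labels))
        else:
            main.append(masked_number)
    return main, apart


main, apart = split_by_role([
    ("****1111", [Match("Ana Example", "owner")]),
    ("****3333", [Match("Ana Example", "agent under a power of attorney")]),
])
```

The input is a list of pairs rather than a dictionary, because two accounts can share the same masked number.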

**A household grouping is a hint, not an answer.** Some systems group accounts into households of their own. An account in the same group as one the advisor confirmed can go on the list as a candidate. Label it with that grouping. The advisor still says which accounts belong.
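
A rough sketch of using a grouping as a hint, assuming the system maps each account key to at most one group label. `grouping_candidates`, the keys and the labels are hypothetical.

```python
def grouping_candidates(group_of: dict[str, str], confirmed: set[str]) -> dict[str, str]:
    """Map each unconfirmed account that shares a group with a confirmed one to its group."""
    # Groups that hold at least one account the advisor confirmed.
    groups = {group_of[key] for key in confirmed if key in group_of}
    # Candidates only: the confirmed set is read here, never changed.
    return {
        key: group
        for key, group in group_of.items()
        if group in groups and key not in confirmed
    }


# Hypothetical account keys and group labels.
group_of = {"acct-a": "group-1", "acct-b": "group-1", "acct-c": "group-2"}
confirmed = {"acct-a"}
print(grouping_candidates(group_of, confirmed))  # {'acct-b': 'group-1'}
```

The result carries each candidate's group so the list can show the label. Nothing joins `confirmed` until the advisor says so.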

**Take the confirmed set as given.** The read goes out with exactly the accounts the advisor confirmed. Its dispatch says the advisor confirmed them, and that a title that doesn't match the household's names is not a mismatch. Never add an account because its owner's name matches. Never drop one because its title looks different. Never widen a single account the advisor named to its household. Never narrow a household to one account. An account outside the confirmed set stays out of the household's figures and documents. It stays out even of a note saying it was left out, because it may be another client's. The search may turn up an unconfirmed account with a tie to the household, such as one where a household member holds a power of attorney. Mention that account in your reply, not in a document. Give the person's role. Ask whether the account belongs in this review. If the advisor says it does, it joins the confirmed set.
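
A minimal sketch of treating the confirmed set as the only input. The dispatch layout, the row fields, the function names and the sample values are all assumptions for illustration.

```python
# Assumed wording of the note the dispatch carries.
DISPATCH_NOTE = (
    "The advisor confirmed these accounts. A title that doesn't match "
    "the household's names is not a mismatch."
)


def build_dispatch(confirmed: frozenset[str]) -> dict:
    """Send exactly the confirmed accounts; names and titles play no part."""
    return {"accounts": sorted(confirmed), "note": DISPATCH_NOTE}


def document_rows(rows: list[dict], confirmed: frozenset[str]) -> list[dict]:
    """Keep confirmed accounts only, with no placeholder for the ones left out."""
    return [row for row in rows if row["account"] in confirmed]


def apply_answer(confirmed: frozenset[str], account: str, belongs: bool) -> frozenset[str]:
    """Grow the set only when the advisor says the account belongs."""
    return confirmed | {account} if belongs else confirmed


# Hypothetical keys and made-up balances.
rows = [{"account": "acct-a", "balance": 10}, {"account": "acct-poa", "balance": 5}]
confirmed = frozenset({"acct-a"})
before = document_rows(rows, confirmed)
after = document_rows(rows, apply_answer(confirmed, "acct-poa", belongs=True))
```

A `frozenset` can't be changed in place, so in this sketch `apply_answer` is the one place an account can be added.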

**Show account numbers masked.** Mask each account number in everything shown to the advisor or written into a document. Never show one in full. A read still needs a way to look each account up, and it gets one in its dispatch. Where the system gives its own key for an account, that key goes in the dispatch. Otherwise the full number does.
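
A sketch of the two forms an account takes: masked for display, and a lookup value for the dispatch. Showing the last four characters is an assumption; the rule doesn't fix a mask format. `mask`, `lookup_value` and the sample values are hypothetical.

```python
from typing import Optional


def mask(number: str) -> str:
    """Display form. Assumption: the last four characters stay visible."""
    # Four characters or fewer would otherwise appear in full, so hide them all.
    if len(number) <= 4:
        return "****"
    return "****" + number[-4:]


def lookup_value(number: str, system_key: Optional[str]) -> str:
    """Dispatch form: the system's own key if it gives one, else the full number."""
    return system_key if system_key else number


# Made-up number and key.
print(mask("123456789"))                    # ****6789
print(lookup_value("123456789", "acct-a"))  # acct-a
```

The fixed-width prefix also hides how long the number is. The result of `lookup_value` belongs in the dispatch only, since it can be the full number.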
