# Fund health

These rules cover the fund-health content a connected platform returns about a portfolio's holdings: its health flags on the funds held, and the fund ideas beside them. They apply whichever read returns that content, whether the platform's fund-health read or a further read such as concentration and flagged issues.

**Fund health is the platform's finding about the holdings as they stand.** Attribute it to the platform and mark each flag †, with one line beneath saying that the platform flagged it and that it is not a recommendation. Word a flag as something to discuss, never as a move on the holding (review, swap, trim, sell).
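
A minimal sketch of that reporting shape, assuming flags arrive as plain strings and that one shared † line sits beneath the whole list. The function name `render_flags`, the heading and footnote wording, and the platform name are hypothetical; the keyword check is a crude stand-in for careful wording and only catches the four moves named in the rule.

```python
import re

# The four moves the rule names, plus any suffix (e.g. "trimming").
# Assumption: a keyword match is only a rough guard, not a full wording check.
MOVE_WORDS = re.compile(r"\b(review|swap|trim|sell)\w*", re.IGNORECASE)


def render_flags(platform: str, flags: list[str]) -> str:
    """Hypothetical helper: attribute flags to the platform and mark each with †."""
    if not flags:
        return ""
    for flag in flags:
        if MOVE_WORDS.search(flag):
            raise ValueError(f"flag reads as a move on the holding: {flag!r}")
    lines = [f"{platform} flags these points to discuss:", ""]
    lines += [f"- {flag} †" for flag in flags]
    # Assumption: one shared line beneath the list covers every flag.
    lines += ["", f"† Flagged by {platform}; not a recommendation."]
    return "\n".join(lines)


# "ExamplePlatform" and the flag text are made up for illustration.
print(render_flags("ExamplePlatform", ["Fund A has a health flag on cost"]))
```

Raising on move wording, rather than silently rewriting it, leaves the rewording to whoever writes the report.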

**Fund health goes where the skill puts it, whichever read returned it.** A flag that comes back from a further read goes to the same place as one from the fund-health read, not into that further read's own write-up.

**Fund health never goes where a figure is measured against a reference, or into a proposed change.** Keep it out of any drift table, draft plan, before-and-after comparison or rationale memo.
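
The two placement rules can be sketched as a single routing step: the destination of fund health depends on the skill, not on the read, and four destinations are barred outright. The function `place`, the section identifiers, and the `<read>_writeup` naming are hypothetical, assuming the skill names one section for fund health.

```python
# Hypothetical identifiers for the four places the rule keeps fund health out of.
BARRED = frozenset({"drift_table", "draft_plan", "before_after", "rationale_memo"})


def place(kind: str, source_read: str, health_section: str) -> str:
    """Hypothetical helper: return the section an item is written into."""
    if kind != "fund_health":
        # Assumption: other content stays in the write-up of the read it came from.
        return f"{source_read}_writeup"
    if health_section in BARRED:
        raise ValueError(f"fund health cannot go in {health_section}")
    # source_read is ignored here: every flag goes to the skill's section.
    return health_section


print(place("fund_health", "concentration", "health_notes"))  # health_notes
```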

**Never overwrite a saved portfolio that an earlier run read its figures from.** That portfolio is the record of what those figures, fund health included, were computed against. Do not update it or write today's holdings into it; save a new portfolio instead.
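
One way to picture this rule is an append-only store that offers no update operation. This is a minimal in-memory sketch, not the platform's API; `PortfolioStore`, its methods, the ID format, and the holdings are all hypothetical.

```python
class PortfolioStore:
    """Hypothetical append-only store: portfolios can be added and read, never changed."""

    def __init__(self) -> None:
        self._saved: dict[str, dict[str, float]] = {}

    def save_new(self, holdings: dict[str, float]) -> str:
        # Nothing is ever deleted, so the count gives a fresh ID (assumed format).
        portfolio_id = f"portfolio-{len(self._saved) + 1}"
        self._saved[portfolio_id] = dict(holdings)  # store a copy
        return portfolio_id

    def read(self, portfolio_id: str) -> dict[str, float]:
        # Return a copy so callers cannot alter the saved record.
        return dict(self._saved[portfolio_id])


store = PortfolioStore()
earlier = store.save_new({"FUND_A": 100.0})  # what an earlier run read from
today = store.save_new({"FUND_A": 120.0})    # today's holdings get a new portfolio
print(store.read(earlier))  # {'FUND_A': 100.0}
```

The sketch is stricter than the rule, since it protects every saved portfolio and so never needs to track which ones a run has read from.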
