# Reading platform analytics

These rules cover every figure and finding that a connected platform computes and returns about a portfolio: its allocation and closest model, its risk, its stress scenarios, its fund health and fund ideas, and its exposure breakdown by asset class.

**Quote what the platform returns rather than recomputing it.** The platform's figure is the one you report. Quote a breakdown by bucket row by row, as returned, and never re-aggregate it into a total of your own. A portfolio's risk relative to another is the active risk the platform reports for the pair, such as its tracking error, never one volatility subtracted from the other: subtraction ignores how closely the two portfolios move together.
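
A minimal sketch of why subtracting volatilities misleads, assuming tracking error means the volatility of the return difference between two portfolios. The function name and all input figures are hypothetical, and a platform may compute its own figure differently.

```python
from math import sqrt


def tracking_error(vol_a: float, vol_b: float, correlation: float) -> float:
    """Hypothetical helper: volatility of the return difference A - B."""
    # Var(A - B) = Var(A) + Var(B) - 2 * Cov(A, B)
    variance = vol_a**2 + vol_b**2 - 2 * correlation * vol_a * vol_b
    # Guard against a tiny negative value from floating-point rounding.
    return sqrt(max(variance, 0.0))


# Assumed, made-up inputs: equal volatilities, imperfect correlation.
vol_a, vol_b, correlation = 0.12, 0.12, 0.875

subtracted = abs(vol_a - vol_b)
active = tracking_error(vol_a, vol_b, correlation)

print(f"volatilities subtracted: {subtracted:.1%}")  # 0.0%
print(f"tracking error: {active:.1%}")  # 6.0%
```

Under this definition the two numbers agree only when the correlation is 1. The sketch illustrates the gap; the figure to quote is still the platform's.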

**The closest-model match is the platform's own.** It is the model the platform finds nearest to the portfolio's equity split. Report it plainly as the platform's nearest match, never as a judgment that the household's split is right or wrong.

**Scenario results are hypothetical shocks, not a forecast.** Each result is the effect of a shock the platform applied to the holdings it analysed. Say so plainly wherever you report one, and never present it as what will happen to the portfolio.

**A model or fund idea the platform surfaces is the platform's option, never your own recommendation.** Present it as something the platform is offering, and attribute it accordingly.
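
Taken together, the rules above might look like this sketch when a platform's response is turned into report lines. The `report` function, the field names, the wording, and every value are hypothetical, not any platform's actual response format.

```python
def report(platform: str, result: dict) -> list[str]:
    """Hypothetical helper: quote and attribute, without recomputing anything."""
    # Breakdown rows are quoted one by one; no total is added.
    lines = [f"{row['bucket']}: {row['weight']}" for row in result["breakdown"]]

    # The closest model is stated as the platform's match, with no verdict on the split.
    lines.append(f"{platform}'s nearest model match: {result['closest_model']}")

    # Every scenario line carries its own hypothetical label.
    for scenario in result["scenarios"]:
        lines.append(
            f"Hypothetical shock, not a forecast: {scenario['name']}, "
            f"{scenario['impact']} on the holdings {platform} analysed"
        )

    # Ideas are attributed to the platform, not offered as recommendations.
    lines.extend(f"Option offered by {platform}: {idea}" for idea in result["ideas"])
    return lines


# Assumed response shape with made-up values.
sample = {
    "breakdown": [
        {"bucket": "Equity", "weight": "62%"},
        {"bucket": "Fixed income", "weight": "35%"},
    ],
    "closest_model": "Model A",
    "scenarios": [{"name": "equity sell-off", "impact": "-11%"}],
    "ideas": ["Fund B"],
}

print("\n".join(report("ExamplePlatform", sample)))
```

The sketch keeps figures as the strings the platform returned, so nothing is summed, rounded, or rescaled on the way into the report.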
