# Portfolio systems that run reports

These rules cover a portfolio system whose tools identify households and accounts, look up a current value, and run reports, but return no structured holdings.

**Lookups go ahead; a report run is confirmed first.** These actions are reads and need no confirmation: searching for a household or account; looking up its current value, owner or address; listing the reports on offer; and reading a report's parameters. Running a report starts a job in the system, so it is not a read. Say roughly what the report will contain, get the advisor's confirmation before running it, and say what is happening while it runs rather than waiting in silence.
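
A minimal sketch of that split between reads and report runs, assuming hypothetical action names (`search`, `get_value`, `run_report` and the rest) and a hypothetical `confirm` callback that asks the advisor a question and returns their yes or no. None of these names comes from a real portfolio system.

```python
from typing import Callable

# Assumption: hypothetical action names; a real system's tools will differ.
READS = {
    "search", "get_value", "get_owner", "get_address",
    "list_reports", "get_report_parameters",
}


def may_proceed(action: str, confirm: Callable[[str], bool], summary: str = "") -> bool:
    """Return True when the action can go ahead."""
    if action in READS:
        return True  # a read never asks the advisor
    if action == "run_report":
        # The question says roughly what the report will contain.
        return confirm(f"Run a report covering {summary}?")
    # An unrecognised action is rejected rather than treated as a read.
    raise ValueError(f"unknown action: {action}")
```

Listing the reads explicitly means an action nobody has classified cannot skip confirmation by default.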

**Set the report's period yourself.** A report's parameters can come back with a date range already filled in, and that default is not the period you are working on. If you pass it through, the report covers some other window and the call still succeeds, so nothing shows that the period is wrong. Before running a report, set its start and end to the period the work covers and never pass a pre-filled range through. State the period wherever the report appears, so a wrong range is visible rather than silent.
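
One way to sketch the override, assuming the parameters arrive as a dictionary with hypothetical `start_date` and `end_date` keys in ISO format. The helper names, the `account` key and all the dates are illustrative only.

```python
from datetime import date


def with_period(defaults: dict, start: date, end: date) -> dict:
    """Copy the parameters, overwriting any pre-filled range."""
    if start > end:
        raise ValueError("start must not be after end")
    # Assumption: hypothetical key names. Later keys win, so the default range is replaced.
    return {**defaults, "start_date": start.isoformat(), "end_date": end.isoformat()}


def period_label(params: dict) -> str:
    """State the period from the parameters that will be sent."""
    return f"{params['start_date']} to {params['end_date']}"


# Illustrative values: the system pre-fills January, the work covers April to June.
prefilled = {"account": "example", "start_date": "2024-01-01", "end_date": "2024-01-31"}
params = with_period(prefilled, date(2024, 4, 1), date(2024, 6, 30))
print(period_label(params))  # prints "2024-04-01 to 2024-06-30"
```

`start` and `end` have no default values, so the period cannot be left unset, and the label is built from the parameters themselves, so it shows the range the report is run with.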

**A report run returns the report, not data you have read.** When a run returns a link to the finished report, hand the advisor that link and say what the report is and the period it covers. Never fetch the link to extract figures, and never treat having produced a report as having read its data. If the advisor comes back to a link that no longer works, confirm in the same way and run the report again rather than troubleshooting the link.
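
A rough sketch of the hand-over and the rerun, assuming a hypothetical `run_report(name, start, end)` callable that returns a link and a hypothetical `confirm` callback that returns the advisor's yes or no. The helper names and message wording are assumptions too.

```python
from typing import Callable, Optional


def hand_over(name: str, link: str, start: str, end: str) -> str:
    """Describe the report and its period; the link is passed on, never opened."""
    return f"{name}, covering {start} to {end}: {link}"


def replace_dead_link(
    name: str,
    start: str,
    end: str,
    confirm: Callable[[str], bool],  # assumption: hypothetical advisor prompt
    run_report: Callable[[str, str, str], str],  # assumption: hypothetical tool, returns a link
) -> Optional[str]:
    """Rerun the report once confirmed; return None if the advisor declines."""
    if not confirm(f"That link no longer works. Run {name} for {start} to {end} again?"):
        return None
    return hand_over(name, run_report(name, start, end), start, end)
```

`replace_dead_link` does not take the old link as an argument, so it has nothing to fetch or troubleshoot.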

**Such a system supplies no holdings, so the holdings come from the advisor.** A current value is not holdings, performance, allocation, drift, gains, fees or flows; never infer any of those from it or from a report. Holdings, with their quantity, market value and cost basis, come from the advisor as an upload, an export or a paste.
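
As a minimal sketch, the rule can be expressed as a record that carries its own source. The `Holding` type, its `security` and `source` fields and the source labels are hypothetical; only quantity, market value, cost basis and the three ways the advisor supplies them come from the rule.

```python
from dataclasses import dataclass
from decimal import Decimal

# Assumption: hypothetical labels for the three ways the advisor supplies holdings.
ADVISOR_SOURCES = {"upload", "export", "paste"}


@dataclass(frozen=True)
class Holding:
    """A hypothetical holding record that accepts only an advisor source."""

    security: str
    quantity: Decimal
    market_value: Decimal
    cost_basis: Decimal
    source: str

    def __post_init__(self) -> None:
        # Any other label, such as a current value or a report, is rejected.
        if self.source not in ADVISOR_SOURCES:
            raise ValueError(f"holdings must come from the advisor, not {self.source!r}")
```

Every field is required, so a record cannot be built from a single current value without the missing fields raising an error.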
